# Meeting Prep Agent: managed-agent template

## Overview

Produces a briefing pack before every client meeting. It shares its source with the [`meeting-prep-agent`](../../plugins/agent-plugins/meeting-prep-agent) Cowork plugin; this directory is the Managed Agent cookbook for `POST /v1/agents`.

## Deploy

```bash
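export ANTHROPIC_API_KEY=sk-ant-...
# MCP endpoints for the CRM and CapIQ connectors
export CRM_MCP_URL=... CAPIQ_MCP_URL=...
# Run from this directory: the script path is relative to it
../../scripts/deploy-managed-agent.sh meeting-prep-agent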
```
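
To catch a missing variable before deploying, a small preflight check can help. A minimal sketch, assuming all three variables must be exported and non-empty; `require_env` is a hypothetical helper, not part of the deploy script.

```bash
# Hypothetical helper: fail if any named variable is not exported or is empty.
# printenv sees only exported variables, which is what a child script inherits.
require_env() {
  missing=0
  for name in "$@"; do
    if [ -z "$(printenv "$name")" ]; then
      echo "missing: $name" >&2
      missing=1
    fi
  done
  return "$missing"
}
```

Chain it in front of the deploy call: `require_env ANTHROPIC_API_KEY CRM_MCP_URL CAPIQ_MCP_URL && ../../scripts/deploy-managed-agent.sh meeting-prep-agent`.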

## Steering events

See [`steering-examples.json`](./steering-examples.json). Runs are typically triggered by your workflow engine from a calendar event.
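
The calendar trigger might look like the sketch below, for an engine that polls upcoming meetings. The `steer_if_due` name and the 24-hour lead time are the sketch's own choices; take the real event format from `steering-examples.json`.

```bash
# Hypothetical trigger: print the client name if the meeting is due for prep.
# Args: client name, meeting start, current time (both in epoch seconds).
steer_if_due() {
  client=$1
  remaining=$(($2 - $3))
  lead=86400 # lead time: 24 hours

  # Skip meetings that already started or are still outside the lead window.
  if [ "$remaining" -gt 0 ] && [ "$remaining" -le "$lead" ]; then
    printf '%s\n' "$client"
  fi
}
```

Passing the current time as an argument (for example `"$(date +%s)"`) keeps the check easy to test. The sketch prints on every poll inside the window, so the engine would need to track which meetings it has already handled.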

## Security & handoffs

Client-provided documents and inbound emails are untrusted, so the agent is split into three tiers:

| Tier | Touches untrusted docs? | Tools | Connectors |
|---|---|---|---|
| `profiler` | No | `Read`, `Grep` | CRM, CapIQ (read-only) |
| **`news-reader`** | **Yes** | `Read`, `Grep` only | None |
| **`pack-writer`** (Write-holder) | No | `Read`, `Write`, `Edit` | None |

`pack-writer` produces `./out/briefing-<client>.pptx`; it never opens client-provided content directly.
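
The table implies two rules that can be checked mechanically: a tier that touches untrusted docs holds no write tools or connectors, and exactly one tier can write. A minimal sketch, assuming a pipe-separated encoding of the table; that encoding and the `check_tiers` helper are hypothetical, not the agent's real config format.

```bash
# Assumed encoding of the table: name|touches_untrusted|tools|connectors
tiers='profiler|no|Read,Grep|CRM,CapIQ
news-reader|yes|Read,Grep|
pack-writer|no|Read,Write,Edit|'

# Hypothetical check: reads tiers on stdin, exits non-zero on a violation.
check_tiers() {
  awk -F'|' '
    {
      # Pad with commas so only whole tool names match.
      tools = "," $3 ","
      writes = index(tools, ",Write,") || index(tools, ",Edit,")
      if (writes) writers++
      # Untrusted input must not meet write tools or connectors.
      if ($2 == "yes" && (writes || $4 != "")) {
        print "unsafe tier: " $1
        bad = 1
      }
    }
    END {
      if (writers != 1) {
        print "expected one Write-holder, found " (writers + 0)
        bad = 1
      }
      exit (bad ? 1 : 0)
    }'
}

printf '%s\n' "$tiers" | check_tiers && echo "tier split ok"
```

Under this split, instructions injected into a client document land in a tier that can neither write files nor reach the CRM or CapIQ.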

**Not guaranteed:** this pack is for the advisor, not the client. No client-facing send.
